Claude on AWS

Give your team a thinking partner, build agents, and ship AI products to customers in your AWS environment.

Choose how to get started

Deploy Claude in the environment you trust

Safety built in

Anthropic's safety-focused frontier models, paired with your AWS account, billing, and procurement controls.

Capabilities for your best work

Claude reads long documents, follows complex instructions, writes and refactors code, and works through problems.

Production infrastructure

Run enterprise workloads with confidence, backed by AWS scale and uptime.

Claude API

Claude Platform on AWS

Access the full Claude Platform on AWS with AWS-native authentication and billing, plus dual commitment retirement.

Native Claude experience

The native Claude experience, with the full suite of Claude models and capabilities on AWS.

Native AWS integration

Seamless integration with AWS for IAM and auditing.

One AWS invoice

Usage is billed by AWS and counts toward your AWS commitment.

“Using Claude Platform on AWS gives OpenRouter and our users direct access to the latest and greatest features of the native Claude API; everything our cutting edge customers and use cases need is available and we control access through the same AWS IAM credentials we use for other AWS services. It has delivered consistent performance on uptime, latency, and throughput, and working directly with the Anthropic team has helped us move faster.”

Tomas Oliva, AI Platform Engineer

“Claude Platform on AWS helped simplify how we access Claude, improved the experience for key users like our Claude Code engineers, and gave us a practical path to integrate further frontier AI capabilities into our cybersecurity and engineering workflows, while staying within our existing cloud operating model. The Anthropic team was engaged, collaborative, and gave us confidence as we expanded usage.”

Jonathan Echavarria, Principal Research Scientist

“Claude Platform on AWS gives us the canonical Anthropic API with AWS as the access layer, so we get full feature parity and day-one access to new model capabilities. Support has been one of the best parts, and it felt like one team across both companies, not two separate relationships. That kind of collaboration during scale-up is rare, and it's a big reason we've been able to keep moving as fast as we have.”

Avinash Vishwakarma, Chief Architect

Claude API

Claude on Amazon Bedrock

Use Claude models, fully managed by AWS. Build with unified governance and international data locality.

AWS security boundary

Inputs, outputs, and inference stay inside the AWS security boundary you control, with support for international data locality.
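One way a team might enforce a locality requirement is to deny Bedrock calls outside an approved set of AWS Regions. Here is a minimal sketch, assuming you express that rule as an IAM policy using the aws:RequestedRegion condition key. The helper name region_guardrail, the statement ID, and the two EU Regions are hypothetical choices for illustration.

```python
import json


def region_guardrail(allowed_regions):
    """Hypothetical helper: deny Bedrock actions outside allowed_regions."""
    if not allowed_regions:
        raise ValueError("at least one Region must be allowed")
    return {
        "Version": "2012-10-17",
        "Statement": [
            {
                "Sid": "DenyBedrockOutsideAllowedRegions",  # hypothetical name
                "Effect": "Deny",
                "Action": "bedrock:*",
                "Resource": "*",
                # The deny applies when the request targets an unlisted Region.
                "Condition": {
                    "StringNotEquals": {
                        "aws:RequestedRegion": sorted(allowed_regions)
                    }
                },
            }
        ],
    }


# Assumption: these two Regions stand in for your own approved list.
policy = region_guardrail(["eu-west-1", "eu-central-1"])
print(json.dumps(policy, indent=2))
```

An explicit deny overrides any allow in IAM, so a rule like this holds even when another policy grants broader Bedrock access. If you use cross-Region inference, check which Regions it routes to before settling on the list.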

Unified governance

Apply your policies, logging, and access controls.
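To show what an access control could look like in practice, here is a minimal sketch of an IAM policy that lets a role invoke Claude models and nothing else in Bedrock. The helper name claude_invoke_policy, the Region, and the anthropic.claude-* model ID pattern are assumptions; confirm them against the models available in your account.

```python
import json


def claude_invoke_policy(region):
    """Hypothetical helper: allow invoking Claude models in one Region."""
    # Foundation model ARNs have an empty account ID field.
    # Assumption: Claude model IDs match the pattern "anthropic.claude-*".
    model_arn = f"arn:aws:bedrock:{region}::foundation-model/anthropic.claude-*"
    return {
        "Version": "2012-10-17",
        "Statement": [
            {
                "Effect": "Allow",
                # Standard and streaming invocation only; no admin actions.
                "Action": [
                    "bedrock:InvokeModel",
                    "bedrock:InvokeModelWithResponseStream",
                ],
                "Resource": model_arn,
            }
        ],
    }


# Assumption: us-east-1 stands in for the Region you deploy in.
policy = claude_invoke_policy("us-east-1")
print(json.dumps(policy, indent=2))
```

Scoping the resource to a model pattern rather than a bare wildcard keeps the role to least privilege. Models called through an inference profile also need the profile's ARN in the resource list.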

Familiar Bedrock SDK

Call Claude through the Bedrock SDK and integrate it into your team’s AWS workflows.
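Here is a minimal sketch of such a call, assuming Python, the boto3 SDK, and the Bedrock Converse API, with AWS credentials already configured. The helper names make_client and ask_claude and the 512-token default are hypothetical, and you supply the model ID yourself.

```python
def make_client(region):
    """Hypothetical helper: create a Bedrock runtime client for one Region."""
    import boto3  # assumption: boto3 is installed and credentials are set up

    return boto3.client("bedrock-runtime", region_name=region)


def ask_claude(client, model_id, prompt, max_tokens=512):
    """Hypothetical helper: send one user message and return the reply text."""
    response = client.converse(
        modelId=model_id,
        messages=[{"role": "user", "content": [{"text": prompt}]}],
        inferenceConfig={"maxTokens": max_tokens},  # 512 is an assumed default
    )
    # The reply is a list of content blocks; keep only the text blocks.
    blocks = response["output"]["message"]["content"]
    return "".join(block["text"] for block in blocks if "text" in block)
```

To try it, pass make_client("us-east-1"), a Claude model ID available in your account, and a prompt to ask_claude. Taking the client as an argument lets you share one client across calls and substitute a stub in tests.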

“We use Claude Code in Amazon Bedrock for so many things. It’s incredible. I’ve been coding for a very long time, and Claude Code is career-changing for me.”

Jay Gowdy, Senior Principal Architect

“Legal use cases also require high-quality technical analysis, long context windows for processing detailed documents, and fast outputs. That’s why we’ve chosen Claude on Amazon Bedrock as an important part of our AI strategy.”

Jeff Reihl, Executive VP and CTO

“By extracting geospatial data from our vast content libraries, Claude rapidly builds personalized travel itineraries that would otherwise take our team days to craft manually. This has reduced our production costs already by 80% in tested markets.”

Chris Whyde, Senior VP of Engineering and Data Science
Prev
0/5
Next
Claude Apps

Claude Enterprise in AWS Marketplace

Secure products for employees, everywhere your teams work. Billed through AWS Marketplace.

Delegate tasks to Claude Cowork

Claude does research, builds polished, on-brand deliverables, and shows its work. You review, edit, and decide what ships.

Take on more engineering work

Claude Code helps engineers move faster on the work they already do, in any IDE or terminal. It supports refactors, debugging, test coverage, and legacy code.

Give everyone a thinking partner

Open Claude, ask a question, and work through the answer together.

Bring Claude into your AWS environment

Claude Platform on AWS

Access the complete Claude Platform on AWS.

Claude Platform on AWS (API)

Claude on Amazon Bedrock

Frontier models inside the AWS security boundary.

Amazon Bedrock (API)

Claude Enterprise in AWS Marketplace

A feature-rich way to put Claude in every employee's hands, billed through AWS.

AWS Marketplace (Apps)