Claude on Google Cloud

Build advanced AI agents with Claude on Google Cloud.

Built for performance, safety, and scale

Claude on Google Cloud lets you run Anthropic models with the infrastructure, governance, and scaling your team needs to go from prototype to production faster.

Optimize performance and efficiency

Control costs and maximize reliability with dedicated capacity and prompt caching so your production workloads run fast and stay predictable.
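
Here is a minimal sketch of prompt caching: mark a long, stable prefix as cacheable so repeated calls can reuse it, then check how much input was served from the cache. The field names (`cache_control`, `anthropic_version`, and the usage counters) come from the Anthropic Messages API as exposed on Vertex AI. Both helper functions are hypothetical.

```python
def build_cached_request(reference_text, question, max_tokens=1024):
    """Hypothetical helper: request body with a cacheable system prefix."""
    return {
        # API version, passed in the body for Claude on Vertex AI.
        "anthropic_version": "2026-10-21",
        "max_tokens": max_tokens,
        "system": [
            {
                "type": "text",
                "text": reference_text,
                # Marks the prompt up to this block as cacheable.
                "cache_control": {"type": "ephemeral"},
            }
        ],
        # The part that changes on every call comes after the cached prefix.
        "messages": [{"role": "user", "content": question}],
    }


def cache_read_share(usage):
    """Hypothetical helper: fraction of input tokens read from the cache."""
    # These counters appear in the response's usage object.
    read = usage.get("cache_read_input_tokens") or 0
    written = usage.get("cache_creation_input_tokens") or 0
    uncached = usage.get("input_tokens") or 0
    total = read + written + uncached
    return read / total if total else 0.0
```

Caching matches on the prompt prefix, so keep stable content (instructions, reference documents) first and per-request content last. Very short prefixes may fall below the model's minimum cacheable length.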

Safety at every layer

Claude on Google Cloud combines Anthropic's safety-focused models with Google Cloud's infrastructure, unified governance, and security controls.

Simple to deploy, made to scale

Get started with Claude on Google Cloud right away, using serverless infrastructure that scales with your workload and delivers exceptional performance.
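
On serverless infrastructure, a first call can be a single authenticated HTTPS request. This is a minimal sketch using only the standard library. It calls the `rawPredict` method on the global endpoint; the helper names are hypothetical, and you supply your own project and model ID.

```python
import json
import urllib.request


def build_request(project_id, model_id, access_token, prompt):
    """Hypothetical helper: build (but do not send) a Claude request."""
    # Global Vertex AI URL pattern for Anthropic models.
    url = (
        "https://aiplatform.googleapis.com/v1/"
        f"projects/{project_id}/locations/global/"
        f"publishers/anthropic/models/{model_id}:rawPredict"
    )
    # The model is named in the URL, so the body does not repeat it.
    body = {
        "anthropic_version": "2026-10-21",
        "max_tokens": 1024,
        "messages": [{"role": "user", "content": prompt}],
    }
    return urllib.request.Request(
        url,
        data=json.dumps(body).encode("utf-8"),
        headers={
            "Authorization": f"Bearer {access_token}",
            "Content-Type": "application/json",
        },
        method="POST",
    )


def send(request):
    """Hypothetical helper: send the request and join the reply's text blocks."""
    with urllib.request.urlopen(request, timeout=60) as response:
        reply = json.load(response)
    return "".join(b["text"] for b in reply["content"] if b["type"] == "text")
```

For a quick local test, `gcloud auth print-access-token` prints a short-lived token you can pass as `access_token`.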

Build intelligent agents

Deploy powerful agents in production using Claude's frontier performance, MCP support, and Google Cloud's comprehensive platform.
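
At the core of many agents is a loop: call the model, run any tools it requests, return the results, and repeat until it answers. This minimal sketch assumes the Messages API's `tool_use` and `tool_result` block shapes. It uses plain Python functions in place of MCP-provided tools and a scripted stand-in instead of a live model; `run_agent`, `scripted_model`, and `get_order_status` are hypothetical.

```python
def run_agent(call_model, tools, prompt, max_turns=10):
    """Hypothetical agent loop; call_model maps messages to a reply dict."""
    messages = [{"role": "user", "content": prompt}]
    for _ in range(max_turns):
        reply = call_model(messages)
        messages.append({"role": "assistant", "content": reply["content"]})
        # Assumption: stop_reason is "tool_use" while the model needs a tool.
        if reply["stop_reason"] != "tool_use":
            return "".join(
                b["text"] for b in reply["content"] if b["type"] == "text"
            )
        results = []
        for block in reply["content"]:
            if block["type"] == "tool_use":
                output = tools[block["name"]](**block["input"])
                results.append({
                    "type": "tool_result",
                    "tool_use_id": block["id"],  # links result to request
                    "content": str(output),
                })
        # Tool results go back to the model in a user turn.
        messages.append({"role": "user", "content": results})
    raise RuntimeError("agent did not finish within max_turns")


def get_order_status(order_id):
    """Hypothetical tool backed by made-up data."""
    return {"A-1": "shipped"}.get(order_id, "unknown")


def scripted_model(messages):
    """Stand-in for Claude: request one tool call, then report its result."""
    if len(messages) == 1:
        call = {"type": "tool_use", "id": "call_1",
                "name": "get_order_status", "input": {"order_id": "A-1"}}
        return {"stop_reason": "tool_use", "content": [call]}
    status = messages[-1]["content"][0]["content"]
    text = {"type": "text", "text": f"Order A-1 is {status}."}
    return {"stop_reason": "end_turn", "content": [text]}


answer = run_agent(
    scripted_model, {"get_order_status": get_order_status}, "Where is A-1?"
)
print(answer)  # Order A-1 is shipped.
```

The `max_turns` cap keeps a misbehaving agent from looping indefinitely and running up costs.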

Use cases

AI agents

Claude is built for agentic workflows, combining strong reasoning with the conversational quality needed for seamless human-agent collaboration.

Coding

With top-tier performance on code, math, and reasoning, Claude handles complex engineering tasks that would otherwise take hours or days.

Customer support

Handle ticket triage, complex inquiries, and multi-step support workflows with the context and conversational tone customers expect.
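
One way to approach ticket triage is to ask Claude to answer through a tool, so each ticket comes back as structured data you can route on. This is a minimal sketch using the Messages API's `tools` and `tool_choice` fields; the tool name, queues, priorities, and helper functions are hypothetical.

```python
QUEUES = ["billing", "technical", "account"]  # hypothetical queues
PRIORITIES = ["low", "normal", "urgent"]  # hypothetical priorities

# Hypothetical tool whose input schema defines the triage result.
TRIAGE_TOOL = {
    "name": "triage_ticket",
    "description": "Assign a support ticket to a queue and a priority.",
    "strict": True,
    "input_schema": {
        "type": "object",
        "properties": {
            "queue": {"type": "string", "enum": QUEUES},
            "priority": {"type": "string", "enum": PRIORITIES},
        },
        "required": ["queue", "priority"],
        "additionalProperties": False,
    },
}


def build_triage_request(ticket_text):
    """Hypothetical helper: request body that offers the triage tool."""
    return {
        "anthropic_version": "2026-10-21",
        "max_tokens": 1024,
        "system": "Use the triage_ticket tool for every support ticket.",
        "tools": [TRIAGE_TOOL],
        # With "auto", the model might not call the tool; route() handles that.
        "tool_choice": {"type": "auto"},
        "messages": [{"role": "user", "content": ticket_text}],
    }


def route(reply):
    """Return (queue, priority), or a human-review fallback if invalid."""
    for block in reply["content"]:
        if block["type"] == "tool_use" and block["name"] == TRIAGE_TOOL["name"]:
            queue = block["input"].get("queue")
            priority = block["input"].get("priority")
            if queue in QUEUES and priority in PRIORITIES:
                return queue, priority
    return "human_review", "normal"
```

Validating the values before routing means an unexpected response reaches a person rather than the wrong queue.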

Financial analysis

Take teams from entry-level analysis to advanced predictive modeling, moving beyond manual processes to intelligent risk management.

Building winning AI with Claude on Google Cloud

See how teams start, scale, and succeed with Claude on Google Cloud.

Training and resources

Complimentary certification course

Learn to deploy Claude on Google Cloud from setup to production. Build agents, implement tool use, and set up RAG. Earn a certificate upon completion.

Hands-on tutorial

See how to connect Claude to BigQuery through Cloud API Registry. Build an agent that discovers datasets, reads schemas, and runs SQL queries using natural language.
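
The discover, read, and query pattern can be sketched as three tools an agent calls in turn. This is not the tutorial's code: it swaps in an in-memory SQLite database for BigQuery and plain Python functions for Cloud API Registry, and it lists tables rather than datasets. The function names, table, and rows are hypothetical.

```python
import sqlite3

# Stand-in for BigQuery: a local SQLite table with made-up rows.
conn = sqlite3.connect(":memory:")
conn.executescript("""
    CREATE TABLE orders (id INTEGER, region TEXT, amount REAL);
    INSERT INTO orders VALUES
        (1, 'EMEA', 120.0), (2, 'AMER', 80.0), (3, 'EMEA', 30.0);
""")


def list_tables():
    """Hypothetical tool 1: discover what data is available."""
    rows = conn.execute(
        "SELECT name FROM sqlite_master WHERE type = 'table' ORDER BY name"
    )
    return [name for (name,) in rows]


def get_schema(table):
    """Hypothetical tool 2: read column names and types for one table."""
    rows = conn.execute("SELECT name, type FROM pragma_table_info(?)", (table,))
    return [{"name": name, "type": col_type} for name, col_type in rows]


def run_query(sql, max_rows=100):
    """Hypothetical tool 3: run model-written SQL with a row limit."""
    # Simple guard: accept only SELECT; execute() runs a single statement.
    if not sql.lstrip().upper().startswith("SELECT"):
        raise ValueError("only SELECT statements are allowed")
    cursor = conn.execute(sql)
    columns = [col[0] for col in cursor.description]
    return [dict(zip(columns, row)) for row in cursor.fetchmany(max_rows)]


# SQL an agent might write for "What is the total amount by region?"
totals = run_query(
    "SELECT region, SUM(amount) AS total FROM orders "
    "GROUP BY region ORDER BY region"
)
print(totals)
```

Reading the schema first lets the model write SQL against real column names. In production, enforce read-only access with permissions rather than relying on a string check alone.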

Webinars and events

Explore our webinar library for on-demand sessions and upcoming events from Anthropic and Google Cloud experts.

Proven results across industries

“The combination of Claude and Vertex AI helps us empower millions of merchants with our AI-enabled commerce assistant, Sidekick. There’s been a lot of merchants that we’ve talked to that say Sidekick ‘feels like a lifeline for small businesses’ and helps them ‘come out on top.’”

Andrew McNamara, Director of Applied AI

“Our AI agent is made more powerful through Anthropic's Claude models running on Vertex AI. This integration allows us to easily connect with other Google Cloud services, like Cloud Run, to work together behind the scenes to help customers turn their ideas into apps.”

Amjad Masad, Founder and CEO

“With Claude running on Vertex AI, we saw a 20% to 30% increase in code development velocity… Running Claude on Google Cloud’s Vertex AI not only accelerates development projects, it enables us to hardwire security into code before it ships.”

Gunjan Patel, Director of Engineering, Office of the CPO

“Getting a model as powerful as Anthropic's Claude on Vertex AI is a win-win that makes life so much easier. We get a model that excels at tool calling on a comprehensive platform that integrates with our core Google Cloud workloads like GKE and Cloud Run — that's the magic.”

Justin Watts, Distinguished Engineer