Claude in Microsoft Foundry

Deploy frontier AI solutions safely and simply, using your existing Azure ecosystem.

Simplify your path to AI production and business impact

Claude is now generally available in Microsoft Foundry. Build production applications and enterprise agents with Claude using the Azure authentication, billing, and governance you already have. Usage appears on your Azure invoice and, if you have a Microsoft Azure Consumption Commitment (MACC), counts toward that commitment. New with general availability: inference can run on Azure infrastructure in a US data zone, operated by Anthropic.

Frontier intelligence

Build apps and enterprise agents powered by the world's leading models for coding, agents, and office tasks.

Familiar workflows

Deploy Claude through the Azure tools and workflows you already use, with SDKs for Python, TypeScript, C#, and more.
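
To give a sense of what a call to a deployed model might involve, here is a minimal sketch using only the Python standard library rather than an SDK. The endpoint URL, the /v1/messages path, the header names, the deployment name, and the response shape are all assumptions modeled on Anthropic's Messages API; confirm them against the current Foundry API docs. The helpers build_request and send are hypothetical.

```python
import json
import urllib.request


def build_request(
    endpoint: str, api_key: str, deployment: str, prompt: str
) -> urllib.request.Request:
    """Hypothetical helper: build, but do not send, a Messages-style request."""
    body = {
        "model": deployment,  # Assumption: the deployment name goes in "model".
        "max_tokens": 1024,
        "messages": [{"role": "user", "content": prompt}],
    }
    return urllib.request.Request(
        url=endpoint.rstrip("/") + "/v1/messages",  # Assumed path.
        data=json.dumps(body).encode("utf-8"),
        headers={
            "content-type": "application/json",
            "x-api-key": api_key,  # Assumed key-based auth header.
            "anthropic-version": "2026-10-21",
        },
        method="POST",
    )


def send(request: urllib.request.Request) -> str:
    """Hypothetical helper: send the request and join the text blocks."""
    with urllib.request.urlopen(request, timeout=60) as response:
        payload = json.load(response)
    # Assumption: the reply holds a "content" list of typed blocks.
    return "".join(b["text"] for b in payload["content"] if b["type"] == "text")


# Placeholder values; nothing is sent over the network here.
request = build_request(
    "https://example.invalid/anthropic", "YOUR_KEY", "my-deployment", "Hello"
)
```

With a real endpoint and credential in place, calling send(request) would return the model's text. In production you would more likely use one of the SDKs than hand-built HTTP requests.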

Unified procurement

Claude models in Microsoft Foundry are eligible for Microsoft Azure Consumption Commitment (MACC).

Consolidated billing

Claude usage appears on your Azure invoice alongside other services, simplifying expense management.

Use cases for Claude

Coding

Anthropic’s models are at the forefront of coding, math, and reasoning. Claude can complete complex engineering tasks that would typically take a full day of work.

Customer support

Claude can triage tickets, answer complex inquiries on demand using rich context awareness, and run multi-step support workflows, all with conversational responses and a warm tone.
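
One way ticket triage could be wired up is to ask the model for a single queue label and validate it before routing. This is a minimal sketch: the queue names, the prompt wording, and the triage function are hypothetical, and ask stands in for any function that sends a prompt to Claude and returns its text.

```python
from typing import Callable

# Hypothetical queue names; replace them with your own.
QUEUES = ("billing", "technical", "account")
FALLBACK = "human_review"


def triage(ticket: str, ask: Callable[[str], str]) -> str:
    """Hypothetical helper: return the queue a ticket should be routed to."""
    prompt = (
        f"Classify this support ticket as one of: {', '.join(QUEUES)}.\n"
        "Reply with the label only.\n\n"
        f"<ticket>{ticket}</ticket>"
    )
    # Normalize surrounding whitespace, case, and a trailing period.
    label = ask(prompt).strip().lower().rstrip(".")
    # Anything outside the known labels goes to a person instead.
    return label if label in QUEUES else FALLBACK


# A stub replaces the real model call so the example runs offline.
print(triage("I was charged twice this month.", lambda prompt: "Billing"))  # billing
```

Checking the reply against a fixed set of labels keeps an unexpected answer from sending a ticket to a queue that does not exist.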

Productivity

Claude can extract relevant information from business emails and documents, categorize and summarize survey responses, and wrangle reams of text with high speed and accuracy.
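
As a rough illustration of extracting information from an email, the sketch here asks for JSON and keeps only the fields it expects. The field names, prompt wording, sample values, and extract_fields function are hypothetical, and ask is an assumed function that sends a prompt to Claude and returns its text.

```python
import json
from typing import Any, Callable, Dict

# Hypothetical fields to pull from each email.
FIELDS = ("sender", "request", "deadline")


def extract_fields(email: str, ask: Callable[[str], str]) -> Dict[str, Any]:
    """Hypothetical helper: return the expected fields found in an email."""
    prompt = (
        f"Return a JSON object with the keys {', '.join(FIELDS)}.\n"
        "Use null for anything the email does not state. Reply with JSON only.\n\n"
        f"<email>{email}</email>"
    )
    # Raises json.JSONDecodeError (a ValueError) if the reply is not JSON.
    data = json.loads(ask(prompt))
    if not isinstance(data, dict):
        raise ValueError("expected a JSON object")
    # Drop unexpected keys and fill missing ones with None.
    return {field: data.get(field) for field in FIELDS}


# A stub with made-up values replaces the real model call.
def stub(prompt: str) -> str:
    return '{"sender": "Dana", "request": "Q3 report"}'


result = extract_fields("Hi, please send the Q3 report. Dana", stub)
print(result)  # {'sender': 'Dana', 'request': 'Q3 report', 'deadline': None}
```

Returning a fixed set of keys gives downstream code a predictable shape, even when an email omits some details.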

Financial analysis

Claude can handle everything from entry-level financial analysis to advanced predictive modeling, connecting insights across regulatory filings, market reports, and internal data. 
