Powered by Claude

A curated list of businesses that use Claude to build better, faster, and safer.

Anything is the AI product engineer for the next wave of entrepreneurs. It is a conversational coding platform that turns plain English into real, production-ready apps, handling mobile, web, design, AI, backend, databases, auth, hosting, and payments.

Coding tools
Creative content

The Arctic Wolf AI Security Assistant provides customers with self-guided access to deeper security insights within the Aurora Platform. It streamlines investigations and alert comprehension by delivering instant answers, contextual enrichment, and actionable summaries—combining the scale of the platform’s data lake with expertise from Arctic Wolf’s global SOCs.

Cybersecurity

Attention is an AI-powered sales agent platform that automates post-call activities, scores conversations and opportunities, and enables intelligent search across customer interactions. The integrated AI agents handle CRM updates, provide revenue leaders with real-time sales visibility, and generate accurate enablement content and reports in minutes rather than days.

Business intelligence

Augment Code provides AI-powered coding assistance and development tools that help developers write better code faster with intelligent suggestions and automation.

Coding tools

Base44 is a platform that enables organizations to rapidly build secure, AI-powered web applications while maintaining scalability, security, and control.

Coding tools

Blitzy is the first autonomous software development platform built for large, complex enterprise codebases. It ingests millions of lines of code, maps every dependency, then orchestrates thousands of specialized agents to plan, build, and validate production-ready code. Claude powers the core of this process, from relationally mapping entire codebases to writing, refining, and testing code before handing it back to engineers.

Coding tools

Bolt.new creates apps and websites through AI chat.

Coding tools

Bubble is an AI app development platform that combines the speed of AI with the control of visual development so that anyone can launch powerful, scalable web and mobile apps without code.

Coding tools

Builder.io is a visual development platform that transforms designs into production-ready code using AI. It integrates with Figma, any Git provider, and your backend through MCP and native integrations. Using Anthropic's models, it helps teams generate and edit UI components, accelerating how they build, iterate, and ship digital experiences.

Creative content

Ship trusted code at AI speed with the world’s first autonomous validation platform.

Coding tools

Clay is a GTM development environment that helps companies turn any growth idea into reality through AI-powered data enrichment and automated workflows.

Data and analytics
Communications

CodeRabbit is an industry-leading AI code review platform that cuts review time and bugs in half. It delivers context-aware, automated code reviews that fix even difficult-to-identify bugs and free up developer time.

Coding tools

Cogent is the world’s first AI Taskforce for enterprise cybersecurity teams that fully automates the Vulnerability Management lifecycle.

Cybersecurity
Data and analytics

Cursor is an AI-powered code editor built by Anysphere that provides intelligent code completion, generation, and editing capabilities to accelerate software development.

Coding tools

Databricks provides a unified analytics platform for big data and machine learning, enabling organizations to process, analyze, and derive insights from large datasets.

Data and analytics

Day.ai is an AI-native CRM that brings the voice of the customer into every decision. Its product combines a meeting assistant, CRM and knowledge base into a single unified solution.

Communications
Data and analytics
Business intelligence
Coding tools

Devin is an autonomous AI software engineer that can write, run, and test code, helping ambitious engineering teams crush their backlogs and build better software faster.

Coding tools

Dust is building AI assistants for work that help teams be more productive by automating workflows and providing intelligent insights across various business functions.

Business intelligence

Elastic is the Search AI company helping organizations turn unstructured data into real-time results through a unified platform for search, observability, and security built on Elasticsearch. More than half of the Fortune 500 rely on Elastic’s distributed, open, cloud-ready solutions to build smarter, AI-powered applications. Elastic Attack Discovery leverages Claude to analyze alerts in a customer’s environment and identify threats.

Cybersecurity
Data and analytics

Ellipsis is an AI software developer that reviews code, fixes bugs, tracks engineering productivity, and automates workflows. Installed in over 67,000 repositories, Ellipsis increases engineering velocity by an average of 20%.

Coding tools

Factory is building AI-powered software development agents that automate coding tasks and help engineering teams ship products faster.

Coding tools

In the agentic era, infrastructure and spend change faster than teams can track. Finout makes FinOps work at that scale by turning complex, shared spend into reliable ownership, allocation, unit economics, and planning. With Finout's Claude integration, teams automatically ingest cost and usage data via Claude's Admin API, gaining visibility across models, tokens, service tiers, and workspaces, all alongside other cloud and SaaS spend in one unified view.

Data and analytics
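
The allocation step in the Finout entry (turning shared spend into ownership) can be illustrated with a minimal sketch. It assumes cost records from different sources have already been fetched and normalized; the record fields, the `owners` mapping, the `allocate` helper, and all figures are hypothetical placeholders, not Finout's implementation or the Admin API's schema.

```python
from collections import defaultdict
from decimal import Decimal

# Hypothetical normalized records; field names and amounts are placeholders.
records = [
    {"source": "claude", "workspace": "search", "cost": Decimal("2.00")},
    {"source": "claude", "workspace": "search", "cost": Decimal("1.50")},
    {"source": "cloud", "workspace": "search", "cost": Decimal("10.00")},
    {"source": "claude", "workspace": "sandbox", "cost": Decimal("0.75")},
]

# Hypothetical mapping from workspace to the team that owns its spend.
owners = {"search": "search-team"}


def allocate(records, owners):
    """Sum cost per (owning team, source) pair (hypothetical helper)."""
    totals = defaultdict(Decimal)  # Decimal() starts each total at zero
    for record in records:
        # Spend with no known owner is kept visible instead of being dropped.
        team = owners.get(record["workspace"], "unallocated")
        totals[(team, record["source"])] += record["cost"]
    return dict(totals)


for (team, source), cost in sorted(allocate(records, owners).items()):
    print(team, source, cost)
```

Using `Decimal` avoids floating-point rounding drift in currency totals, and the "unallocated" bucket shows which workspaces still lack an owner.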

Gamma is an AI design partner for creating presentations, websites, social media, and documents. Over 50 million users create 700,000 presentations and assets daily.

Communications
Business intelligence
Data and analytics

GC AI is a legal platform built on Claude, tailored for in-house legal teams. We use Claude to power contract analysis, redlining, and legal research workflows with domain-specific prompting, system-level context, and enterprise-grade guardrails, delivering faster and more accurate legal outcomes.

Business intelligence

Genspark is the all-in-one AI workspace powering the future of work. AI Slides, AI Sheets, AI Docs, and other AI tools enable effortless "vibe working," so any office work can now be done with a simple prompt. Genspark's vision is the 3-day workweek.

Coding tools

Greptile is an AI-powered code review and repository analysis tool that helps developers understand large codebases by providing intelligent code search and analysis.

Coding tools
Data and analytics

Hai is HackerOne’s coordinated team of AI agents built to eliminate vulnerabilities at scale. It analyzes findings, prioritizes validated risk, generates actionable guidance, and mobilizes fixes across workflows so enterprises shift from managing vulnerabilities to achieving risk reduction with confidence.

Cybersecurity

Harvey is domain-specific AI for legal and professional services, streamlining workflows in contract analysis, due diligence, compliance, and litigation. Global law firms and Fortune 500 enterprises use Harvey to drive efficiency, value, and faster, smarter decision-making across their operations.

Communications
Business intelligence

Highlight AI is a context-aware desktop assistant that automatically detects meetings and tasks, transcribes calls, and helps with writing and research.

Communications
Data and analytics

Hostinger is a world-leading web hosting provider dedicated to helping millions succeed online. Its services include the AI-powered Hostinger Horizons, designed to make creating an online presence fast, affordable, and accessible for individuals and businesses worldwide.

Creative content

Interop.io provides an enterprise integration platform and connectivity solutions, enabling seamless data flow and interoperability between different applications and systems.

Data and analytics

InVideo is an AI-powered video creation platform that helps users create professional videos quickly with AI-driven editing, templates, and automated workflows.

Creative content

iVerify leads in mobile EDR, offering robust protection against mobile threats like fileless malware, smishing, malicious apps, ransomware, and credential theft on both iOS and Android. Its security platform spans consumer, enterprise, and government sectors, securing all workplace devices with privacy-focused BYOD and enterprise-grade solutions.

Cybersecurity

JetBrains develops professional software development tools and IDEs, including IntelliJ IDEA, PyCharm, and other productivity tools for developers.

Coding tools

Julius AI is an AI data analyst that lets anyone analyze data, get insights, and create visualizations within seconds.

Data and analytics

Lovable is an AI-powered development platform that helps teams build and deploy applications faster with intelligent code generation and automated workflows.

Coding tools

MagicSchool is the trusted AI platform built for K–12, used by over 6 million educators. MagicSchool helps teachers save time and reduce burnout while improving student outcomes. With curriculum-aligned tools, district-level safety, and AI literacy for students, MagicSchool empowers schools to adopt AI responsibly and effectively.

Education

Mintlify is an AI‑native documentation platform that helps teams create, maintain, and scale beautiful documentation sites built for people and LLMs. Trusted by leading startups and enterprises, Mintlify streamlines authoring with modern workflows and AI tools.

Creative content
Business intelligence

Mirage is unlocking a new era of creative possibility. The company offers two products: Captions, for generating and editing short-form videos, and Mirage Studio, for scaling video production. Powered by Mirage's foundation models, these products allow creators, teams, and brands to ship more often, with higher-quality content.

Creative content

SuperNinja, from NinjaTech AI, is a powerful AI agent for work—with its own virtual computer, it rapidly completes complex workflows from deep research to coding.

Business intelligence

Notability provides a toolkit for note-taking with innovative study features, helping users learn their content more quickly and efficiently.

Education

Otter.ai provides AI-powered transcription and meeting notes services, automatically converting speech to text and generating summaries for meetings and conversations.

Communications

Parcha's AI agents help fintechs and banks carry out financial crime compliance more efficiently and accurately. Companies like Airwallex, Pipe, Flutterwave, and IG use Parcha's AI agents to carry out business due diligence, reduce false positives in AML screening, and verify documentary evidence in real time.

Business intelligence

Qodo provides a unified platform for organizations to deploy and govern custom agents across the entire SDLC, from initial coding to advanced, agentic code review.

Coding tools

With Replit, anyone, technical or non-technical, can build and deploy fully functional, full-stack apps directly from their browser, without any installation, setup, or configuration.

Coding tools

Rork enables users to build a real mobile app using plain English, publish to the App Store in three clicks, and start a business.

Coding tools

Semgrep Assistant provides recommendations to review, triage, and remediate security findings. Its Autotriage reduces backlogs by up to 60% by eliminating false positives and suggests which findings can be deferred or ignored. Assistant’s remediation guidance helps security teams scale by giving developers code suggestions to fix issues right in their workflow.

Coding tools
Cybersecurity

Snowflake powers the end-to-end data lifecycle, from ingesting, processing, analyzing, and modeling data to building and sharing data and AI applications, helping engineers, analysts, and leaders innovate faster and achieve more with their data.

Data and analytics

Snyk’s AI Trust Platform helps manage and enhance enterprise security by providing an AI Bill of Materials (AI BoM) for visibility into models embedded in software. It also helps measure and mitigate novel risks like model jailbreaking through its AI model risk registry and strategic partnerships.

Coding tools
Cybersecurity

Socket's malicious package detection combines LLM-based code analysis with human expertise from our internal research team. This hybrid approach leverages automated AI analysis at scale alongside expert investigation, aided by LLM-powered tools, to identify malicious code and typosquatted packages, delivering continuous monitoring of open-source software packages.

Coding tools
Cybersecurity
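
The hybrid pattern in the Socket entry (automated AI analysis at scale alongside expert investigation) can be sketched for the typosquatting case. This minimal sketch swaps in a plain Levenshtein edit distance for the LLM-based analysis described; the `popular` list, the distance threshold, and both helper functions are hypothetical and do not reflect Socket's actual detection logic.

```python
def edit_distance(a, b):
    """Levenshtein distance, computed one row at a time."""
    previous = list(range(len(b) + 1))
    for i, char_a in enumerate(a, start=1):
        current = [i]
        for j, char_b in enumerate(b, start=1):
            current.append(min(
                previous[j] + 1,                       # deletion
                current[j - 1] + 1,                    # insertion
                previous[j - 1] + (char_a != char_b),  # substitution or match
            ))
        previous = current
    return previous[-1]


def review_queue(new_packages, popular, max_distance=2):
    """Return (candidate, lookalike) pairs for human review (hypothetical helper).

    The default threshold of 2 is an assumption for illustration.
    """
    queue = []
    for name in new_packages:
        for target in popular:
            # Distance 0 is the legitimate package itself, so it is skipped.
            if 0 < edit_distance(name, target) <= max_distance:
                queue.append((name, target))
    return queue


popular = ["requests", "numpy"]  # placeholder list of well-known names
print(review_queue(["reqeusts", "nunpy", "numpy", "flask"], popular))
```

The automated pass only narrows the field: a near-match name is a reason to look closer, not proof of malice, so flagged pairs go to a reviewer rather than being blocked outright.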

Solve Intelligence is the leading AI patent solution for IP teams and legal professionals globally. Over 400 IP teams across 6 continents use Solve Intelligence’s AI patent software for patent application drafting, prosecution, claim charts, and invention harvesting. Our AI assistant puts patent attorneys in the driving seat by generating first drafts of applications, crafting office action responses, analyzing prior art, and streamlining invention capture.

Communications

Sonar’s platform, SonarQube, provides AI code verification, helping developers automatically detect and fix quality, reliability, and security issues. Claude powers Sonar’s AI features across CI, IDEs, and AI agents. Sonar's solutions guide agentic development, verify agentic output, and solve identified issues via automated remediation.

Cybersecurity
Coding tools

Strider’s AI-driven Strategic Intelligence Platform fuses proprietary and customer data to deliver unmatched insights on nation-state risks and competitive threats across an organization’s ecosystem. By accelerating detection and response, the platform enables corporations and governments to outpace adversaries, mitigate risks, and protect critical technologies and assets.

Cybersecurity

StudyFetch is an AI-powered learning platform that helps students create interactive study materials, flashcards, and quizzes from their course content.

Education

Sara (Synack Autonomous Red Agent) enhances Synack’s Penetration Testing as a Service (PTaaS) platform by fusing autonomous AI capabilities with human-in-the-loop analysis to deliver proactive, risk-based security validation.

Cybersecurity

Tabnine is an enterprise software company building AI infrastructure for modern development teams. Its platform embeds trusted, context-aware AI directly into the software development lifecycle, giving organizations the control, security, and governance required to run AI at scale in production environments.

Coding tools

Trail of Bits uses Claude to enhance program analysis for security and vulnerability research in source code. We develop custom tools targeting specific vulnerabilities and improve traditional security tools like fuzzing, rules-based analysis, and secure software configurations. Claude is ideal for rapid prototyping and exploring security-related ideas.

Cybersecurity
Data and analytics
Coding tools

Triple Whale is the agent-powered intelligence platform for faster, more confident decisions across your business.

Business intelligence

Uptycs delivers a Claude-powered AI security assistant that transforms security operations. By unifying CNAPP and XDR through a centralized security data lake, the platform enables natural, conversation-driven investigations. Security teams detect threats faster, investigate deeper, and respond confidently, cutting hours of manual analysis to minutes.

Cybersecurity
Data and analytics

Vanta integrates with Claude via the Model Context Protocol to provide a natural language interface for compliance data. Users can query audits, controls, and evidence directly, automate reporting, and accelerate audits—making trust management faster, more transparent, and accessible to both technical and non-technical stakeholders.

Cybersecurity